# Slack integration
Source: https://claude.com/docs/connectors/slack/index

Install the Claude app in your Slack workspace, and let Claude search Slack with the Slack connector

You can use Claude with Slack in two ways. [Claude Tag](/docs/claude-tag/overview), which an admin sets up once for your whole team, puts Claude inside your Slack workspace. The Slack connector lets Claude in claude.ai search your workspace's channels, direct messages, and files for context. The connector is available on Team and Enterprise plans, and the [Claude app in Slack](#install-the-claude-app-in-slack) must be installed first.

By the end of this page, you will have installed the app and, if your plan includes the connector, turned it on and asked Claude a question that draws on Slack.

The earlier per-user Claude in Slack app, where each person connected their own Claude account to chat with @Claude, is retired. If no organization has connected a workspace to Claude Tag, people who mention or message @Claude there get a reply saying that the workspace isn't set up for Claude Tag.

> [!NOTE]
>
> These cases are covered on other pages:
>
> * **Setting up Claude for your team in Slack**: see [Set up Claude Tag](/docs/claude-tag/admins/setup-overview). Claude Tag is available on [Team and Enterprise plans](/docs/claude-tag/overview#plans-that-include-claude-tag).
> * **Moving from the earlier per-user Claude in Slack app**: see [Migrate from the earlier Claude in Slack](/docs/claude-tag/admins/migrate-from-earlier).
> * **Using Claude on your own on a Pro, Max, or Ultra plan**: see [Projects in Claude Code](https://code.claude.com/docs/en/claude-projects).

## Install the Claude app in Slack

A Slack admin adds the app to the workspace.

**1. Find the app**

Open the Claude app's listing in the Slack App Marketplace.

**2. Add the app to Slack**

Select **Add to Slack**, then review and approve the app for your organization.

**3. Choose where to deploy**

Deploy the app org-wide or to specific workspaces.

To add the app to more workspaces later, open your Slack management workspace, go to **Integrations > Installed apps > Add to more workspaces**, and turn on each workspace that should have it.

To set up Claude to answer in the workspace, see [Set up Claude Tag](/docs/claude-tag/admins/setup-overview).

## Search Slack with the connector

The Slack connector is available on Team and Enterprise plans. With it turned on, Claude in claude.ai can search your workspace's channels, direct messages, and files to answer your questions. Install the [Claude app in Slack](#install-the-claude-app-in-slack) before you enable the connector.

### Enable the connector

An Owner enables the connector for the organization once, and then each member connects their own account.

**1. Enable the connector for your organization**

An Owner goes to [**Organization settings > Connectors**](https://claude.ai/admin-settings/connectors) in claude.ai and enables the Slack connector.

**2. Open your connectors**

Go to [**Customize > Connectors**](https://claude.ai/customize/connectors) in claude.ai. **Customize** is the page that holds your connectors, skills, and plugins.

**3. Connect Slack**

Find **Slack** and select **Connect**.

When the connection succeeds, the **Connect** button on the Slack connector changes to **Disconnect**.
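
The connector's prerequisites build on each other, so the first one that isn't met is the one to fix. The checks can be sketched as a short script. This is a minimal illustration of the order described on this page, not a Claude or Slack API: `SlackSetup`, its fields, `next_step`, and the lowercase plan names are all hypothetical, and you would fill in the values yourself.

```python
from dataclasses import dataclass

# Plans that include the Slack connector. The lowercase spelling is an assumption.
CONNECTOR_PLANS = {"team", "enterprise"}


@dataclass(frozen=True)
class SlackSetup:
    """Hypothetical record of how far setup has progressed."""

    plan: str               # the organization's Claude plan
    app_installed: bool     # a Slack admin added the Claude app
    org_enabled: bool       # an Owner enabled the connector
    member_connected: bool  # the member selected Connect


def next_step(setup: SlackSetup) -> str:
    """Hypothetical helper: return the first unmet prerequisite, or "Ready"."""
    if setup.plan.lower() not in CONNECTOR_PLANS:
        return "The connector requires a Team or Enterprise plan"
    if not setup.app_installed:
        return "Ask a Slack admin to install the Claude app"
    if not setup.org_enabled:
        return "Ask an Owner to enable the Slack connector"
    if not setup.member_connected:
        return "Select Connect in Customize > Connectors"
    return "Ready"


# The app is installed, but no Owner has enabled the connector yet.
print(next_step(SlackSetup("Team", True, False, False)))
# Ask an Owner to enable the Slack connector
```

Returning only the first unmet check points you to the right person to ask: a Slack admin, an Owner, or yourself.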

### Try the connector

In a conversation, select **+** at the lower left of the message box, select **Connectors**, and turn on **Slack**. Then ask a question about something discussed in your workspace. For example, ask Claude:

* What did the team decide about the launch date in #product-planning last week?
* Find the thread about the vendor contract renewal and summarize it.

Claude searches your workspace's channels, direct messages, and files, then answers from what it finds.

## Manage your connections

You can check the app's connection from inside Slack, and you can disconnect the app and the connector separately.

To view your connection status, select **Claude** in your Slack sidebar and open the **Home** tab, which shows your connection details.

To disconnect, follow the steps for the connection you want to remove:

* **Claude app in Slack**: on the app's **Home** tab in Slack, select **Disconnect** to disconnect your Claude account
* **Slack connector**: go to [**Customize > Connectors**](https://claude.ai/customize/connectors), find **Slack**, and select **Disconnect**

> [!NOTE]
>
> Disconnecting removes your account connection, and your past Slack conversations with Claude are deleted within 30 days.

## Privacy and data

Conversations with Claude in Slack are kept apart from your claude.ai history:

* Conversations you start in Slack don't appear in your claude.ai chat history; each platform keeps its own conversation history
* If you disconnect, your Slack conversations with Claude are deleted within 30 days
* Your workspace's Slack retention policies apply to the messages in Slack
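
If you track data removal for your own records, the 30-day window gives a latest expected deletion date. This is a minimal sketch that adds 30 days to the date you disconnect; the `latest_deletion_date` helper and the example date are illustrative.

```python
from datetime import date, timedelta

# If you disconnect, conversations are deleted within 30 days.
DELETION_WINDOW = timedelta(days=30)


def latest_deletion_date(disconnected_on: date) -> date:
    """Hypothetical helper: the last day of the 30-day deletion window."""
    return disconnected_on + DELETION_WINDOW


# Hypothetical disconnect date.
print(latest_deletion_date(date(2025, 1, 15)))  # 2025-02-14
```

The result is an upper bound, since deletion can happen earlier in the window. It doesn't account for your workspace's Slack retention policies.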

## Next steps

* [Claude Tag](/docs/claude-tag/overview): the current product, which gives your team one Claude identity set up by an admin
* [Add a connector from the directory](/docs/connectors/getting-started#add-a-connector-from-the-directory): find a connector for another service in the directory and connect it
* [Connectors directory](/docs/connectors/directory): browse verified and community integrations